# Mods

Claude Code mods are plugins with a hooks module. They can change what Claude Code does and draw their own UI, such as a pane with buttons or a line above the prompt. There is one folder per mod. Each folder is a complete plugin, with a README (based on [`_template/README.md`](../../_template/README.md)) that explains how the mod was built.

| Mod | What it does |
| --- | --- |
| [`blast-radius/`](blast-radius/) | Holds a risky shell command (`rm -rf`, `git reset --hard`, a force push, a migration) and shows what it would change, with Proceed and Cancel buttons. |
| [`replay-theater/`](replay-theater/) | Lets you step through the file edits Claude made in the last turn, one diff at a time. |
| [`token-weather/`](token-weather/) | Draws a live forecast of the context window above the prompt. |

These mods need Claude Code 2.1.287 or later, which loads mods by default.
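
To check your installed version against that minimum, here is a minimal sketch. It assumes `claude --version` prints the version number as its first word and that your `sort` supports `-V` (version sort). `version_at_least` is a hypothetical helper written for this example.

```bash
# Hypothetical helper: succeeds when version $1 is at least version $2.
# Assumes `sort -V` is available. If $2 sorts first (or ties), then $1 >= $2.
version_at_least() {
  [ "$(printf '%s\n%s\n' "$2" "$1" | sort -V | head -n 1)" = "$2" ]
}

if command -v claude >/dev/null 2>&1; then
  # Assumption: the first word of the output is the version number.
  installed="$(claude --version | awk '{print $1; exit}')"
  if version_at_least "$installed" 2.1.287; then
    echo "Claude Code $installed is new enough"
  else
    echo "Claude Code $installed is older than 2.1.287"
  fi
else
  echo "claude is not on your PATH"
fi
```

Version sort matters here: a plain text comparison would rank 2.1.99 above 2.1.287.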

## Install

Try one mod for a single session:

```bash
git clone https://github.com/anthropics/claude-code-playground.git
cd claude-code-playground/claude-code/mods
claude --plugin-dir ./token-weather
```

Or, from inside `claude-code/mods`, add this folder as a local marketplace, then install the mods you want:

```bash
claude plugin marketplace add ./
claude plugin install token-weather@claude-code-playground-mods --scope user
```
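
To install all three mods, you can repeat the same install command for each one. This sketch assumes each plugin's name matches its folder name, as it does for `token-weather`. `print_install_commands` is a hypothetical helper that only prints the commands, so you can read them before running anything.

```bash
marketplace="claude-code-playground-mods"

# Hypothetical helper: prints one install command per mod without running it.
# Assumption: each plugin name matches its folder name.
print_install_commands() {
  for mod in blast-radius replay-theater token-weather; do
    echo "claude plugin install ${mod}@${marketplace} --scope user"
  done
}

print_install_commands
```

Once the marketplace is added and you have reviewed the mods, run `print_install_commands | sh` in the same shell to install them.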

See the [Claude Code plugins documentation](https://code.claude.com/docs/en/plugins) for how plugins and marketplaces work, and for how to review a plugin before you install it.
