# Blast Radius

A Claude Code mod that holds a risky shell command and shows you what it would change before it runs. We're sharing it as a small, complete example of a mod that pauses a tool call and asks you to decide.

## What this shows

When Claude calls Bash with one of the commands below, Blast Radius holds the call, works out what the command would touch, and opens a pane with two buttons: **Proceed** runs the command, **Cancel** refuses it. On Cancel, Claude sees the refusal and the reason.

| Command | What the pane shows |
|---|---|
| `rm -r`, `rm -f`, `rm -rf` | The files it would delete, with the count and total size. Globs and `~` are expanded. |
| `git reset --hard` | The files with uncommitted changes, from `git status --porcelain`, plus the summary line from `git diff --shortstat`. |
| `git checkout -- .`, `git restore .` | The files with unstaged changes. |
| `git clean` | The untracked paths it would remove, from `git clean -n` with the same flags. |
| `git push --force` (also `-f`, `--force-with-lease`, `+ref`) | The commits on the remote branch that your HEAD doesn't have, which the push would drop. |
| `manage.py migrate`, `db:migrate`, `alembic upgrade`, `prisma migrate` | The pending migrations, from the tool's own status command. |
| any other `migrate` | A note that it can't list the pending migrations for that tool. |
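
Each Git row in the table has a read-only command that previews the damage. This is a minimal sketch of those previews in a temporary repo, not the mod's own code. `git status --porcelain`, `git diff --shortstat` and `git clean -n` come from the table; `git diff --name-only` and the `HEAD..origin/main` range are standard Git, and all file and branch names are sample data. Save it as a script rather than pasting it into a shell.

```bash
#!/usr/bin/env bash
set -eu
export LC_ALL=C   # keep Git's messages in English

work=$(mktemp -d)
trap 'rm -rf "$work"' EXIT

# Hypothetical identity, so commits work without any Git config.
commit() { git -c user.name=demo -c user.email=demo@example.com commit -q -m "$1"; }

# A local repo on a branch named main, with a bare repo as origin.
git init -q --bare "$work/remote.git"
git init -q "$work/repo"
cd "$work/repo"
git symbolic-ref HEAD refs/heads/main
git remote add origin "$work/remote.git"

echo one > a.txt && git add a.txt && commit first
echo two > b.txt && git add b.txt && commit second
git push -q origin main

git reset -q --hard HEAD~1   # HEAD is now one commit behind origin/main
echo edit >> a.txt           # an unstaged change to a tracked file
echo tmp > scratch.txt       # an untracked file

# git reset --hard: files with uncommitted changes.
reset_preview=$(git status --porcelain)
reset_summary=$(git diff --shortstat)

# git checkout -- . or git restore .: files with unstaged changes.
restore_preview=$(git diff --name-only)

# git clean -fd: the same flags, plus -n for a dry run.
clean_preview=$(git clean -n -f -d)

# git push --force: commits on the remote branch that HEAD doesn't have.
push_preview=$(git log --format=%s HEAD..origin/main)

printf '%s\n' "$reset_preview" "$reset_summary" "$restore_preview" \
  "$clean_preview" "$push_preview"
```

None of the five preview commands changes the working tree or the remote, which is what makes them safe to run before you decide.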

Every other command runs as normal. If the command line changes folder first, with `cd dir &&`, `pushd`/`popd` or `git -C dir`, Blast Radius measures in that folder. A `cd` inside `( ... )` applies only inside the parentheses, as it does in the shell.
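
The folder matters because the same relative path can name different files. This small sketch shows the shell rule the mod follows, with `ls` standing in for the risky command; the folder and file names are hypothetical.

```bash
#!/usr/bin/env bash
set -eu

work=$(mktemp -d)
trap 'rm -rf "$work"' EXIT
cd "$work"

# Two folders called build (hypothetical names), each with a different file.
mkdir -p app/build build
touch app/build/inner.o build/outer.o

# Inside the parentheses, build means app/build.
inside=$( (cd app && ls build) )

# After the parentheses close, the cd is gone and build means ./build.
(cd app)
outside=$(ls build)

# A plain cd stays in effect for the rest of the line.
cd app && chained=$(ls build)

echo "inside=$inside outside=$outside chained=$chained"
# inside=inner.o outside=outer.o chained=inner.o
```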

The patterns it demonstrates:

- Holding a `tool.call` until the user answers, and returning `{ deny }` with a reason Claude can act on.
- Drawing the same report in a `Pane`, or in the `AbovePrompt` band when the terminal is too narrow for a pane.
- Measuring with `$.process.run`, passing paths as arguments so nothing in them runs as shell.
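
The last pattern is easiest to see side by side. This is a minimal sketch in plain shell, where a quoted argument stands in for an entry in the `$.process.run` argument list. The file name and the `injected` marker are hypothetical.

```bash
#!/usr/bin/env bash
set -eu

work=$(mktemp -d)
trap 'rm -rf "$work"' EXIT
cd "$work"

# A hypothetical file whose name is also valid shell code.
name='$(touch injected)'
echo data > "$name"

# Reports whether the code in the file name has run.
state() { if [ -e injected ]; then echo ran; else echo clean; fi; }

# As an argument: du receives the name as plain text.
du -k "./$name" > /dev/null
as_argument=$(state)

# Pasted into a shell string: the inner shell executes the $(...) part.
sh -c "du -k ./$name" > /dev/null
as_string=$(state)

echo "as_argument=$as_argument as_string=$as_string"
# as_argument=clean as_string=ran
```

This matters because measuring happens before you choose Proceed or Cancel, so anything that ran during it would run without your approval.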

## Demo

`rm -rf build` held, with the files it would delete:

![Blast Radius holding rm -rf build in a pane](screenshots/blast-radius-pane.png)

After Cancel, Claude reports that nothing was deleted:

![Claude reports the command was cancelled](screenshots/blast-radius-cancelled.png)

On the second try, after Proceed, Claude reports that the folder was deleted:

![Claude reports the folder was deleted after Proceed](screenshots/blast-radius-proceeded.png)

`git reset --hard` in a 120-column terminal, where the report is drawn in the band above the prompt:

![Blast Radius showing git reset --hard in the band above the prompt](screenshots/blast-radius-band.png)

## How it was built

- **Model:** built with Claude in Claude Code. The test runs and screenshots used Claude Sonnet 5. The mod itself doesn't call a model.
- **Prompt(s):** the mod started as one of ten ideas Claude wrote for mods. This is the idea as written:

  > **Blast Radius.** _See what a command will touch, before it runs._ When Claude runs a risky shell command, like `rm`, `git reset`, or a migration, the mod opens a pane. The pane lists the files and branches the command would change. The developer presses Proceed, or Cancel. It uses `tool.call` to hold the call, and `ui.render` on `Pane`, with `Button` elements. It adds a safety check, and it doesn't remove any, so it's safe to show. _A bigger project,_ because each command needs its own dry run.

  The build prompt, which picked this idea and two others by number:

  > implement 1,2,7. give me zips for them. test them in claude code and get me screenshots of what they look like when used.

- **Transcript:** not shared. The build ran in an internal workspace.
- **Iterations:**
  - A hook has a 10-second budget for its own code, which is far too short to wait for a person. Time spent inside a `$` call doesn't count, so the hold is a loop that waits on `$.process.run(["sleep", "0.25"])` until a button's `onPress` sets the decision.
  - A pane needs room. In a narrow terminal Claude Code doesn't place it, so the mod checks `isPlaced` and draws the report in the `AbovePrompt` band instead.
  - Cancel has the focus when the pane opens, so pressing Enter refuses the command rather than running it.
  - An independent review before release found two problems in the measuring step, both fixed:
    - A file named like a `find` action (for example `-delete`) that a glob matched could be read as an action while measuring, so relative paths now go to `find` with `./` in front.
    - A `cd` earlier on the command line was ignored, so the wrong folder was measured; the mod now follows `cd` and `git -C`.
  - The same review led to smaller fixes:
    - Overlapping holds are queued, and the buttons always answer the command shown.
    - An error while holding refuses the command.
    - `git clean -e`, `src:dst` and `HEAD` force pushes are measured correctly.
    - Sizes use `du -k`, which works on macOS as well as Linux.
  - Tested in Claude Code, before those fixes:
    - `rm -rf build` was held for more than 30 seconds, Cancel kept the files and Proceed deleted them.
    - `git reset --hard` listed the two changed files and Cancel kept them.
    - `git clean -fdx` was held.
    - Force pushes and migrations were checked against the command classifier only, not run.
  - The fixes are covered by tests of the classifier, the measuring step and the hold queue, run with Node against a stand-in for Claude Code; they haven't been re-run in a live session.
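
The `./` fix from the review can be sketched in shell. `find` treats an argument that starts with `-` as part of its expression, so a file called `-delete` has to reach it as `./-delete`. The `count_files` helper and the file names are hypothetical; the mod's own measuring code may differ.

```bash
#!/usr/bin/env bash
set -eu

work=$(mktemp -d)
trap 'rm -rf "$work"' EXIT
cd "$work"

# Hypothetical helper: count the files under the given paths.
count_files() {
  for path in "$@"; do
    shift   # drop the original argument, then append the safe form
    case $path in
      /* | ./*) set -- "$@" "$path" ;;     # cannot be mistaken for an expression
      *)        set -- "$@" "./$path" ;;   # "-delete" becomes "./-delete"
    esac
  done
  find "$@" -type f | wc -l | tr -d ' '
}

mkdir build
touch build/a.o build/b.o ./-delete

# The glob matches both build and -delete. Without the prefix, an argument list
# such as "find build -delete -type f" would delete build while measuring it.
count=$(count_files *)
echo "$count"   # 3
```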

## Run it

**Requirements:**

- Claude Code 2.1.287 or later, where mods load by default. The mod was built and tested on 2.1.280, and `claude plugin validate` passes on 2.1.285.
- `bash`, `git`, `find` and `du` on your `PATH`. For migrations, the project's own tool (for example `python3 manage.py showmigrations`).
- For the side pane, a terminal about 144 columns wide or more. Narrower terminals get the band above the prompt.

No environment variables or configuration.
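
A quick way to check these requirements, as a sketch. The tool list and the 144-column figure come from the list above; the figure is approximate, and the `layout_for` helper and the 80-column fallback are assumptions for illustration.

```bash
#!/usr/bin/env bash
set -eu

# Collect any required tool that isn't on PATH.
missing=""
for tool in bash git find du; do
  command -v "$tool" > /dev/null 2>&1 || missing="$missing $tool"
done
echo "missing tools:${missing:- none}"

# Print the Claude Code version if it's installed, to compare with the minimum.
if command -v claude > /dev/null 2>&1; then claude --version; fi

# Hypothetical helper: the layout to expect at a given width (144 is approximate).
layout_for() { if [ "$1" -ge 144 ]; then echo pane; else echo band; fi; }

# Read the terminal width; assume 80 columns when there is no terminal.
cols=$({ stty size < /dev/tty; } 2> /dev/null | cut -d' ' -f2)
cols=${cols:-80}
echo "$cols columns: expect the $(layout_for "$cols")"
```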

**Steps:**

1. Clone this repository and go to this folder's parent:

   ```bash
   git clone https://github.com/anthropics/claude-code-playground.git
   cd claude-code-playground/claude-code/mods
   ```

2. Check the plugin:

   ```bash
   claude plugin validate ./blast-radius
   ```

3. Try it for one session:

   ```bash
   claude --plugin-dir ./blast-radius
   ```

   Or install it, with the other mods here, from the local marketplace in this folder (see the [mods README](../README.md)):

   ```bash
   claude plugin marketplace add ./
   claude plugin install blast-radius@claude-code-playground-mods --scope user
   ```

   Remove it with `claude plugin uninstall blast-radius@claude-code-playground-mods --scope user`.

4. Ask Claude to run something risky in a throwaway repo, for example "delete the build folder with rm -rf build".
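
If you don't have a throwaway repo handy, this sketch makes one with something for `rm -rf build`, `git reset --hard` and `git clean` to find. It assumes you run it from the `mods` folder; the file names and the commit identity are hypothetical.

```bash
#!/usr/bin/env bash
set -eu

# Assumption: the current folder is claude-code/mods.
plugin="$PWD/blast-radius"

demo=$(mktemp -d)
cd "$demo"
git init -q

# One committed file, then an uncommitted edit for git reset --hard to report.
echo hello > notes.txt
git add notes.txt
git -c user.name=demo -c user.email=demo@example.com commit -q -m "first"
echo edit >> notes.txt

# An untracked build folder for rm -rf build and git clean to report.
mkdir build
for i in 1 2 3; do echo data > "build/out$i.o"; done

# Print the command that starts a session in the new repo.
echo "cd \"$demo\" && claude --plugin-dir \"$plugin\""
```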

**Using the pane:**

- Press `1` for Proceed or `2` for Cancel. You can also click a button, or Tab to it and press Enter.
- In the band above the prompt, `1` or `2` works while the input is empty.
- If nobody answers within 10 minutes, the command is refused.
- If you interrupt the turn (Esc), the command is refused.
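
These rules add up to "refuse unless someone chose Proceed". Here is a minimal sketch of that logic as a polling loop with the same 0.25-second wait the mod uses. The `hold` helper and the decision file are hypothetical stand-ins: in the mod, a button's `onPress` sets the decision.

```bash
#!/usr/bin/env bash
set -eu

work=$(mktemp -d)
trap 'rm -rf "$work"' EXIT

# Hypothetical helper: poll a decision file for at most $2 waits of 0.25 s.
hold() {
  ticks=0
  while [ "$ticks" -lt "$2" ]; do
    if [ -s "$1" ]; then
      case $(cat "$1") in
        1) echo proceed ;;   # only an explicit Proceed lets the command run
        *) echo deny ;;      # Cancel, an interrupt or anything unexpected
      esac
      return
    fi
    sleep 0.25
    ticks=$((ticks + 1))
  done
  echo deny                  # nobody answered in time
}

limit=$((10 * 60 * 4))       # 10 minutes at four waits per second

# Proceed arrives half a second after the hold starts.
(sleep 0.5; echo 1 > "$work/first") &
proceeded=$(hold "$work/first" "$limit")
wait

echo 2 > "$work/second"
cancelled=$(hold "$work/second" "$limit")

# No answer is ever written; a two-wait limit keeps the demo short.
timed_out=$(hold "$work/third" 2)

echo "$proceeded $cancelled $timed_out"   # proceed deny deny
```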

## Notes / limitations

- It reads the command text and doesn't fully parse shell, so these aren't caught: `$(...)`, aliases, `eval`, `bash -c "..."`, `xargs rm`, `find -delete`, scripts that call `rm`, and wrappers such as `timeout 5 rm`, `doas rm`, `time -p rm` or `env -i rm`.
- Only the first risky part of a command line is measured, and the pane shows the command on one line, truncated if it's long. Proceed runs the whole line as written.
- It follows `cd`, `pushd`, `popd` and `git -C` on the same line, starting from the session's working folder. It can't measure after `cd -` or in a folder that doesn't exist; the pane says so and still holds the command.
- In a narrow terminal the report is drawn in the band above the prompt, which only one mod can use at a time. If another mod that draws there (such as Replay Theater or Token Weather in this folder) takes the band, the Proceed and Cancel buttons may not show, and the command is refused after 10 minutes. Use a wider terminal, or turn the other mod off, when you rely on Blast Radius.
- One command is held at a time. A second risky call, from a subagent for example, waits until the first is answered.
- It only watches the Bash tool. File edits and other tools aren't held.
- The `rm` count is approximate: a path matched twice is counted twice, and a file name with a line break is not counted. The list shows the first 10 files. Counts come from `find` and sizes from `du -k`, so a size is the space used on disk, in whole kilobytes, not the length of the file. A very large tree can take a few seconds to measure.
- The force-push list uses your last fetch of the remote branch. Without one, it can't list the dropped commits, and it says so. When the push names no remote, it assumes `origin`.
- To list pending migrations, it runs the tool's own status command (for example `python3 manage.py showmigrations`), which loads your project's code before you choose Proceed or Cancel. If that fails, the pane says it couldn't list them.
- A few harmless commands are held too, such as a commit whose message contains `; rm -rf`.
- It holds a call, but it doesn't sandbox it: after you press Proceed, the command runs as written.
- This is a safety net, not a permission system. Use [permission rules](https://code.claude.com/docs/en/settings) for a hard block.
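
The missed wrappers and the harmless holds in this list have the same cause: matching on text. This sketch uses a deliberately simple, hypothetical pattern (`rm` with `-r` or `-f`, at the start of the line or after `;`, `&` or `|`). It is not the mod's classifier, but it fails in the same two directions.

```bash
#!/usr/bin/env bash
set -eu

# Hypothetical pattern, for illustration only.
pattern='(^|[;&|])[[:space:]]*rm[[:space:]]+-[a-zA-Z]*[rf]'

# Prints "held" when the command text matches, "allowed" otherwise. Nothing is run.
classify() {
  if printf '%s\n' "$1" | grep -Eq "$pattern"; then echo held; else echo allowed; fi
}

classify 'rm -rf build'                            # held
classify 'cd app && rm -r build'                   # held
classify 'timeout 5 rm -rf build'                  # allowed: a wrapper comes first
classify 'ls | xargs rm -rf'                       # allowed: xargs comes first
classify 'bash -c "rm -rf build"'                  # allowed: rm follows a quote
classify 'git commit -m "cleanup; rm -rf notes"'   # held, though nothing is deleted
```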

## Dependencies

| Name | Version | License (SPDX) | Source |
| --- | --- | --- | --- |
| None | | | |

The mod has no packages to install. It calls tools that are already on the machine (listed under Requirements).

## Third-party notices

Git is a trademark of Software Freedom Conservancy. Python is a registered trademark of the Python Software Foundation. npm is a trademark of npm, Inc. Django is a registered trademark of the Django Software Foundation. Rails and Ruby on Rails are trademarks of David Heinemeier Hansson. Prisma is a trademark of Prisma Data, Inc. Alembic is an open-source project of the SQLAlchemy authors. Use of these names here is descriptive and implies no endorsement.

---

Shared as-is as part of claude-code-playground. Not an official Anthropic product; no support or maintenance is implied. See the root README and LICENSE.
