# Replay Theater

A Claude Code mod that lets you step through the file edits Claude made in the last turn, one diff at a time. We're sharing it as an example of a mod that records tool calls without changing them, then gives you a pane with buttons to review them afterwards.

## What this shows

While a turn runs, Replay Theater records each file edit Claude makes (the Edit, Write and MultiEdit tool calls). For each one it keeps the file and the text before and after the change. When the turn ends, a hint appears above the prompt:

```text
▶ Replay: 5 edits (press r)  [ Replay ]
```

Open the replay, and a pane shows one edit at a time: the file, the tool, a count of added and removed lines, and a short diff in red and green. A strip of numbered cells lists every step, with the current one highlighted, and the header gives your position, such as "step 2 of 5". The Prev and Next buttons move through the steps, and Close dismisses the pane.
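
As a rough picture of what the pane computes for each step, here is a minimal sketch of the header, the counts and the strip. The `Step` and `DiffLine` types, the function names and the exact text layout are assumptions for illustration, and square brackets stand in for the highlight.

```typescript
// Hypothetical shapes for a recorded step; the mod's real types may differ.
interface DiffLine {
  kind: "add" | "del" | "same";
  text: string;
}
interface Step {
  file: string;
  tool: "Edit" | "Write" | "MultiEdit";
  diff: DiffLine[];
}

// `index` is zero-based, but the header counts from 1.
function stepHeader(index: number, total: number): string {
  return `step ${index + 1} of ${total}`;
}

// File, tool, and the number of added and removed lines (assumed layout).
function stepSummary(step: Step): string {
  const added = step.diff.filter((line) => line.kind === "add").length;
  const removed = step.diff.filter((line) => line.kind === "del").length;
  return `${step.file}  ${step.tool}  +${added} -${removed}`;
}

// One numbered cell per step; brackets mark the current one.
function stepStrip(index: number, total: number): string {
  const cells: string[] = [];
  for (let i = 0; i < total; i++) {
    cells.push(i === index ? `[${i + 1}]` : ` ${i + 1} `);
  }
  return cells.join("");
}

console.log(stepHeader(1, 5)); // prints "step 2 of 5"
console.log(stepStrip(1, 5)); // prints " 1 [2] 3  4  5 "
```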

Replay Theater only watches. It never blocks, changes or delays an edit.
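
One way to write a handler that only watches is sketched below: record a copy of the call, swallow any recording error, and always hand the original event to `next(e)`. The handler takes the `($, e, next)` arguments that Claude Code passes to every hook. `ToolCall` and `watchEdits` are this example's own names, not the mod API.

```typescript
// A tool call: the tool's name in `tool`, with its arguments beside it.
interface ToolCall {
  tool: string;
  [arg: string]: unknown;
}

const EDIT_TOOLS = ["Edit", "Write", "MultiEdit"];

// Hypothetical helper: builds a handler that observes edits and passes every call on.
function watchEdits<R>(record: (e: ToolCall) => void) {
  return async ($: unknown, e: ToolCall, next: (e: ToolCall) => R | Promise<R>): Promise<R> => {
    try {
      if (EDIT_TOOLS.includes(e.tool)) {
        // Record a shallow copy rather than the event object itself.
        record({ ...e });
      }
    } catch {
      // A failure while recording must not stop the edit, so ignore it.
    }
    // Always forward the original, unmodified event.
    return next(e);
  };
}

const seen: ToolCall[] = [];
const onToolCall = watchEdits<{ result: string }>((e) => seen.push(e));
onToolCall({}, { tool: "Edit", old_string: "greet", new_string: "welcome" }, () => ({ result: "ok" }));
onToolCall({}, { tool: "Read", file_path: "README.md" }, () => ({ result: "ok" }));
console.log(seen.length); // prints 1
```

Because the record happens before `next(e)`, the handler never learns whether the edit went through, which matches the limitation that denied or failed edits still show in the replay.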

The patterns it demonstrates:

- Recording from `tool.call` and always passing the call on with `next(e)`.
- Grouping work by turn with `turn.start` and `turn.complete`, and ignoring those events for subagent turns, so a subagent's edits stay in the main turn's replay.
- A slash command (`/replay`) registered from `session.start` and handled in `command.run`.
- A `Pane` with `Button` elements and hotkeys, with a fallback to the `AbovePrompt` band.
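
The turn-grouping pattern can be sketched as a small state holder. The `TurnRecorder` class and its method names are this sketch's own; the caller passes in whether the turn is a subagent turn.

```typescript
// Helper that groups recorded edits by main turn.
class TurnRecorder<T> {
  private pending: T[] = []; // edits from the turn in progress
  replay: T[] = []; // edits from the last turn that had any

  onTurnStart(subagentTurn: boolean): void {
    if (subagentTurn) return; // keep collecting into the main turn
    this.pending = [];
  }

  onEdit(step: T): void {
    this.pending.push(step);
  }

  onTurnComplete(subagentTurn: boolean): void {
    if (subagentTurn) return; // wait for the main turn to finish
    // A turn with no edits leaves the previous replay in place.
    if (this.pending.length > 0) this.replay = this.pending;
    this.pending = [];
  }
}

const recorder = new TurnRecorder<string>();
recorder.onTurnStart(false); // main turn
recorder.onEdit("a.ts");
recorder.onTurnStart(true); // subagent turn
recorder.onEdit("b.ts"); // made by a subagent
recorder.onTurnComplete(true);
recorder.onTurnComplete(false);
console.log(recorder.replay.join(", ")); // prints "a.ts, b.ts"
```

Keeping `pending` apart from `replay` means the last replay stays readable while a new turn is still running.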

## Demo

After a rename, the hint above the prompt:

![The Replay hint above the prompt after a turn with five edits](screenshots/replay-theater-hint.png)

The pane, on step 1 of 5:

![The Replay Theater pane showing step 1 of 5](screenshots/replay-theater-pane.png)

A Write step for a new file, capped at 12 lines:

![A Write step for a new file, with the diff capped at 12 lines](screenshots/replay-theater-write.png)

The pane, drawn inline above the prompt in an 80-column terminal:

![The pane drawn inline in an 80-column terminal](screenshots/replay-theater-80-columns.png)

## How it was built

- **Model:** built with Claude in Claude Code. The test runs and screenshots used Claude Sonnet 5. The mod itself doesn't call a model.
- **Prompt(s):** the mod started as one of ten ideas Claude wrote for mods. This is the idea as written:

  > **Replay Theater.** _Scrub through what Claude just did._ After a turn, a pane opens with a timeline of every edit. Buttons step forward and back, and each step shows its diff. It uses `ui.render` on `Pane`, with `Button` elements, and it records each edit from `tool.call`. It builds on the built-in diff mod. A developer would install it to review a long run in a minute, and it makes a strong demo clip. _A bigger project,_ because the timeline needs its own state.

  The build prompt, which picked this idea and two others by number:

  > implement 1,2,7. give me zips for them. test them in claude code and get me screenshots of what they look like when used.

- **Transcript:** not shared. The build ran in an internal workspace.
- **Iterations:**
  - The idea had the pane open by itself after each turn. The built mod shows a one-line hint above the prompt instead, and opens the pane when you ask for it with `/replay` or the Replay button.
  - A pane only takes the keyboard while nothing else holds it. When the band's Replay button is pressed, the band holds the keys, so the mod hides the band and waits briefly before it opens the pane.
  - A Write can replace a whole file, so the diff keeps only one line of context around each change, and caps each step at 12 lines.
  - Tested in Claude Code: a rename across three files made 5 edits, and the pane stepped through all of them with Prev, Next and Close. A Write of a new file showed as one step.
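
The diff trimming (one line of context, 12 lines per step) might look like the sketch below. The `DiffLine` type, `trimDiff` and the `+`/`-` prefixes are this sketch's own.

```typescript
// This sketch's shape for one line of a full diff.
interface DiffLine {
  kind: "add" | "del" | "same";
  text: string;
}

const CONTEXT = 1; // unchanged lines kept on each side of a change
const MAX_LINES = 12; // lines shown per step
const PREFIX = { add: "+", del: "-", same: " " }; // display prefixes for this sketch

function trimDiff(diff: DiffLine[]): string[] {
  // True if line i is a change or sits within CONTEXT lines of one.
  const nearChange = (i: number): boolean => {
    const last = Math.min(diff.length - 1, i + CONTEXT);
    for (let j = Math.max(0, i - CONTEXT); j <= last; j++) {
      if (diff[j].kind !== "same") return true;
    }
    return false;
  };

  const out: string[] = [];
  let skipping = false;
  diff.forEach((line, i) => {
    if (nearChange(i)) {
      out.push(PREFIX[line.kind] + line.text);
      skipping = false;
    } else if (!skipping) {
      out.push("⋯"); // one marker per skipped run
      skipping = true;
    }
  });

  // Show up to MAX_LINES lines, then say how many more there are.
  if (out.length <= MAX_LINES) return out;
  return [...out.slice(0, MAX_LINES), `… ${out.length - MAX_LINES} more lines`];
}

const same = (text: string): DiffLine => ({ kind: "same", text });
const trimmed = trimDiff([
  same("a"), same("b"), same("c"),
  { kind: "del", text: "d" }, { kind: "add", text: "D" },
  same("e"), same("f"), same("g"),
]);
console.log(JSON.stringify(trimmed)); // prints ["⋯"," c","-d","+D"," e","⋯"]
```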

## Run it

**Requirements:**

- Claude Code 2.1.287 or later, where mods load by default. The mod was built and tested on 2.1.280, and `claude plugin validate` passes on 2.1.285.
- A terminal. The pane is placed inline above the prompt, or docked to the right in the fullscreen layout.

No environment variables or configuration.

**Steps:**

1. Clone this repository and go to this folder's parent:

   ```bash
   git clone https://github.com/anthropics/claude-code-playground.git
   cd claude-code-playground/claude-code/mods
   ```

2. Check the plugin:

   ```bash
   claude plugin validate ./replay-theater
   ```

3. Try it for one session:

   ```bash
   claude --plugin-dir ./replay-theater
   ```

   Or install it from the local marketplace in the `mods` folder, which also holds the other mods (see the [mods README](../README.md)):

   ```bash
   claude plugin marketplace add ./
   claude plugin install replay-theater@claude-code-playground-mods --scope user
   ```

4. Ask Claude for a change that edits files, for example "rename the function greet to welcome everywhere".
5. When the turn ends, open the replay in one of two ways:
   - Type `/replay` and press Enter.
   - Press `ctrl+x` then `Tab` to focus the band above the prompt, then press `r` (or Enter on the Replay button).
6. In the pane:

   | Key | Action |
   |---|---|
   | `n` | Next step |
   | `p` | Previous step |
   | `c` or `Escape` | Close the pane |

   Mouse clicks on the buttons work too. The replay stays available until the next turn that edits files. A turn with no edits keeps the previous replay.

## Notes / limitations

- The diff shows up to 12 lines per step, then "… N more lines". Unchanged lines are kept only next to a change, and a skipped run shows as "⋯".
- For Edit, the diff is between `old_string` and `new_string`, not the whole file. The file's line numbers aren't shown.
- For Write, the old text is read from disk just before the write. Files over 400 lines are shown as all removed, then all added, with no line matching.
- Edits are recorded when the tool is called. An edit that you then deny, or that fails, still shows in the replay.
- The replay is kept in memory for the current session only. It is lost when Claude Code restarts or the plugin reloads.
- Edits made by subagents are included in the main turn's replay.
- Claude Code 2.1.280 has no MultiEdit tool. The mod handles MultiEdit, one step per edit, for builds that have it. That path is untested.
- If the terminal can't place a pane, the replay is drawn in the band above the prompt instead. That fallback is untested, because the pane was placed at both widths we tried (80 and 120 columns).
- The band above the prompt is shared. If another mod also draws there, only one of them shows.
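
The notes on Edit, Write and MultiEdit can be sketched as two functions: one picks the before and after text for each tool, and one diffs it. This README doesn't name the matching method, so the longest-common-subsequence (LCS) diff here is a stand-in. The `readFile` callback is this sketch's own.

```typescript
// The tool's input fields, tagged with the tool name for this sketch.
interface Change { old_string: string; new_string: string }
type EditCall =
  | ({ tool: "Edit"; file_path: string } & Change)
  | { tool: "Write"; file_path: string; content: string }
  | { tool: "MultiEdit"; file_path: string; edits: Change[] };
interface Step { file: string; before: string; after: string }

// `readFile` (hypothetical) returns the text on disk, or null for a new file.
function toSteps(call: EditCall, readFile: (path: string) => string | null): Step[] {
  switch (call.tool) {
    case "Edit": // only the two strings, not the whole file
      return [{ file: call.file_path, before: call.old_string, after: call.new_string }];
    case "Write": // old text is read just before the write
      return [{ file: call.file_path, before: readFile(call.file_path) ?? "", after: call.content }];
    case "MultiEdit": // one step per edit
      return call.edits.map((c) => ({ file: call.file_path, before: c.old_string, after: c.new_string }));
  }
}

const MAX_MATCH_LINES = 400;

function lineDiff(before: string, after: string): string[] {
  const a: string[] = before === "" ? [] : before.split("\n");
  const b: string[] = after === "" ? [] : after.split("\n");

  // Over 400 lines: all removed, then all added.
  if (a.length > MAX_MATCH_LINES || b.length > MAX_MATCH_LINES) {
    return [...a.map((l) => "-" + l), ...b.map((l) => "+" + l)];
  }

  // Stand-in method: lcs[i][j] is the LCS length of a[i..] and b[j..].
  const lcs = Array.from({ length: a.length + 1 }, () => new Array<number>(b.length + 1).fill(0));
  for (let i = a.length - 1; i >= 0; i--) {
    for (let j = b.length - 1; j >= 0; j--) {
      lcs[i][j] = a[i] === b[j] ? lcs[i + 1][j + 1] + 1 : Math.max(lcs[i + 1][j], lcs[i][j + 1]);
    }
  }

  // Walk the table, preferring removals before additions on a tie.
  const out: string[] = [];
  let i = 0;
  let j = 0;
  while (i < a.length || j < b.length) {
    if (i < a.length && j < b.length && a[i] === b[j]) {
      out.push(" " + a[i]);
      i++;
      j++;
    } else if (i < a.length && (j === b.length || lcs[i + 1][j] >= lcs[i][j + 1])) {
      out.push("-" + a[i++]);
    } else {
      out.push("+" + b[j++]);
    }
  }
  return out;
}

const [step] = toSteps({ tool: "Write", file_path: "a.txt", content: "a\nx\nc" }, () => "a\nb\nc");
console.log(JSON.stringify(lineDiff(step.before, step.after))); // prints [" a","-b","+x"," c"]
```

With this method the table grows with the product of the two line counts, about 160,000 cells at 400 lines each.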

## Dependencies

| Name | Version | License (SPDX) | Source |
| --- | --- | --- | --- |
| None | | | |

## Third-party notices

None.

---

Shared as-is as part of claude-code-playground. Not an official Anthropic product; no support or maintenance is implied. See the root README and LICENSE.
