# Token Weather

A Claude Code mod that draws a live forecast of your context window in the band above the prompt. We're sharing it as the smallest of the three mods here: one hooks module that reads real usage figures and draws one line of UI.

## What this shows

```text
 ☂  Showers  67% of context  134.4k / 200k   last turns ▁▂█  ▲ +98.3k last turn
```

After each turn, the band shows:

- a weather icon and word for how full the window is,
- the percentage used, and the tokens used out of the window,
- a chart of the last 12 turns, drawn with block characters, and
- how much the last turn added.

| Used      | Forecast          |
|-----------|-------------------|
| under 25% | ☀ Clear           |
| 25–49%    | ☁ Cloudy          |
| 50–74%    | ☂ Showers         |
| 75–89%    | ☇ Storm           |
| 90% and up | ↯ Compact soon   |
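
The table is a threshold lookup. Here is a minimal sketch of it, not the mod's source. The thresholds, icons and words come from the table; the names `Forecast`, `BANDS` and `forecastFor` are hypothetical.

```typescript
// Hypothetical names throughout; only the thresholds, icons and words come from the table.
type Forecast = { icon: string; word: string };

// Each band applies while the percentage is strictly below `below`.
const BANDS: Array<{ below: number; forecast: Forecast }> = [
  { below: 25, forecast: { icon: "☀", word: "Clear" } },
  { below: 50, forecast: { icon: "☁", word: "Cloudy" } },
  { below: 75, forecast: { icon: "☂", word: "Showers" } },
  { below: 90, forecast: { icon: "☇", word: "Storm" } },
];

function forecastFor(percent: number): Forecast {
  // The bands are in ascending order, so the first match is the right one.
  for (const band of BANDS) {
    if (percent < band.below) return band.forecast;
  }
  // Anything at 90% or above falls through to the last row.
  return { icon: "↯", word: "Compact soon" };
}

console.log(forecastFor(67).word); // Showers
```

Testing against exclusive upper bounds means a fractional value such as 49.6 still lands in exactly one band.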

The numbers are real, not estimated. After each main-loop turn, the mod calls `$.session.usage()` and reads `context`:

- `tokens`: the input tokens the last response was answered over (uncached, cache-written and cache-read together),
- `window`: the context window of the session's model, and
- `percent`: `tokens` divided by `window`, as a percentage.

These are the same figures the status line shows (`total_input_tokens`, `context_window_size`, `used_percentage`). The call is free: the mod doesn't ask for a breakdown, so no token-count request is sent.
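
These three fields, plus the previous turn's `tokens`, are enough for the numeric part of the band. A minimal sketch, with a whole-number percentage and one decimal place for thousands, as in the sample band. `ContextUsage`, `formatK` and `formatReading` are hypothetical names, and the previous reading of 36,100 tokens is derived from the sample band (134.4k minus 98.3k).

```typescript
// Hypothetical type: mirrors the three `context` fields listed above.
interface ContextUsage {
  tokens: number;
  window: number;
  percent: number;
}

// Hypothetical helper: thousands with one decimal, dropping a trailing ".0".
function formatK(tokens: number): string {
  return `${(tokens / 1000).toFixed(1).replace(/\.0$/, "")}k`;
}

// Hypothetical helper: builds the percentage, totals and last-turn change.
function formatReading(current: ContextUsage, previousTokens: number): string {
  const delta = current.tokens - previousTokens;
  const change = `▲ +${formatK(delta)}`;
  const used = `${formatK(current.tokens)} / ${formatK(current.window)}`;
  return `${Math.round(current.percent)}% of context  ${used}  ${change} last turn`;
}

console.log(formatReading({ tokens: 134400, window: 200000, percent: 67.2 }, 36100));
// 67% of context  134.4k / 200k  ▲ +98.3k last turn
```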

| Hook | What it does |
|------|--------------|
| `session.start` | Takes a first reading, so the band shows before the first turn. |
| `turn.complete` | Takes a reading after each main-loop turn. Subagent turns are skipped. |
| `ui.render` with `{component: "AbovePrompt"}` | Draws the band as one line. |
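
The first two hooks take readings and the third draws the band. A minimal sketch of that shared state, leaving out hook registration. `ReadingLog`, its methods, the `isSubagent` flag and the synchronous `readTokens` callback (standing in for reading `tokens` from `$.session.usage()`) are all hypothetical.

```typescript
// The chart covers the last 12 turns.
const MAX_READINGS = 12;

// Hypothetical class: not the mod's actual code or Claude Code's API.
class ReadingLog {
  private readings: number[] = [];
  private readTokens: () => number;

  // `readTokens` is a hypothetical stand-in for the usage call.
  constructor(readTokens: () => number) {
    this.readTokens = readTokens;
  }

  // session.start: drop old history and take a first reading.
  onSessionStart(): void {
    this.readings = [this.readTokens()];
  }

  // turn.complete: record main-loop turns only, keeping the newest readings.
  onTurnComplete(isSubagent: boolean): void {
    if (isSubagent) return;
    this.readings.push(this.readTokens());
    this.readings = this.readings.slice(-MAX_READINGS);
  }

  // ui.render: return a copy so drawing cannot change the history.
  snapshot(): number[] {
    return this.readings.slice();
  }
}

let fakeTokens = 0;
const readingLog = new ReadingLog(() => fakeTokens);
readingLog.onSessionStart();
fakeTokens = 36100;
readingLog.onTurnComplete(false); // main-loop turn: recorded
readingLog.onTurnComplete(true); // subagent turn: skipped
console.log(readingLog.snapshot().join(", ")); // 0, 36100
```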

## Demo

After the first turn, 18% full:

![Token Weather reading Clear at 18% of context](screenshots/token-weather-clear.png)

After reading four large files, 67% full:

![Token Weather reading Showers at 67% of context](screenshots/token-weather-showers.png)

After one more file, 81% full. Claude Code's own notice reads 90%, because it measures usage against the auto-compact point rather than the full window (see the limitations):

![Token Weather reading Storm at 81% of context](screenshots/token-weather-storm.png)

## How it was built

- **Model:** built with Claude in Claude Code. The test runs and screenshots used Claude Haiku 4.5, because its 200k window shows the forecast change within a few turns. The mod itself doesn't call a model.
- **Prompt(s):** the mod started as one of ten ideas Claude wrote for mods. This is the idea as written:

  > **Token Weather.** _A live forecast of your context window._ A band above the prompt draws a small chart of context use for each turn, as weather icons. It's clear when the window is mostly empty, and stormy when it's nearly full. It uses `ui.render` on the `AbovePrompt` component, with the `Svg` element, and it updates on `turn.complete`. I haven't confirmed which event or call gives the token counts, so that needs a check. Developers would share it because it looks good in a screenshot, and it answers "why did Claude forget that?" at a glance. The status line only shows text. _A weekend build._

  The build prompt, which picked this idea and two others by number:

  > implement 1,2,7. give me zips for them. test them in claude code and get me screenshots of what they look like when used.

- **Transcript:** not shared. The build ran in an internal workspace.
- **Iterations:**
  - The idea left open where the token counts come from. The build found `$.session.usage()`, which returns the same figures as the status line, so the mod shows real numbers rather than an estimate.
  - The idea drew the chart with the `Svg` element. The terminal can't draw `Svg`, so the chart is a row of block characters.
  - The first icons were emoji, which weren't in the test terminal's font. The mod uses single-width text symbols instead, which line up in any terminal font.
  - Tested in Claude Code on a test repo of five 42 KB source files. Three turns, each reading more files, moved the band from ☀ 18% to ☂ 67% to ☇ 81%.

## Run it

**Requirements:**

- Claude Code 2.1.287 or later, where mods load by default. The mod was built and tested on 2.1.280, and `claude plugin validate` passes on 2.1.285.
- A terminal. `AbovePrompt` is drawn on the terminal surface only.

No environment variables or configuration.

**Steps:**

1. Clone this repository and go to this folder's parent:

   ```bash
   git clone https://github.com/anthropics/claude-code-playground.git
   cd claude-code-playground/claude-code/mods
   ```

2. Check the plugin:

   ```bash
   claude plugin validate ./token-weather
   ```

3. Try it for one session:

   ```bash
   claude --plugin-dir ./token-weather
   ```

   Or install it from the local marketplace in the `mods` folder, which also lists the other mods here (see the [mods README](../README.md)):

   ```bash
   claude plugin marketplace add ./
   claude plugin install token-weather@claude-code-playground-mods --scope user
   ```

4. Work as normal. The band updates after each turn.

## Notes / limitations

- **The percentage is of the full window.** Claude Code's own "context used" notice measures against the auto-compact point, which is lower than the full window, so the two can differ. In testing, the band read 81% when the notice read 90%.
- **The band updates once per turn**, not during a turn.
- **The chart's bars are relative** to the fullest turn shown, so growth shows even at low fill. The percentage is the absolute figure.
- **The history resets** when a session starts or the plugin reloads.
- **On a 1M-token window**, ordinary work stays at ☀ for a long time. That's accurate: 25% of that window is 250k tokens.
- **One band per session.** Another plugin that draws `AbovePrompt` competes for the same band.
- **Before the first response**, the band reads 0%, because no response has reported usage yet.
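
The relative scaling of the chart's bars can be sketched as follows. This sketch uses eight block heights and rounds down, which reproduces the `▁▂█` in the sample band. `BLOCKS` and `sparkline` are hypothetical names.

```typescript
// Eight block heights, lowest to highest.
const BLOCKS = "▁▂▃▄▅▆▇█";

// Hypothetical helper: scales each reading against the largest one shown.
function sparkline(readings: number[]): string {
  const peak = Math.max(0, ...readings);
  return readings
    .map((tokens) => {
      // Before the first response every reading is 0, so avoid dividing by 0.
      if (peak === 0) return BLOCKS[0];
      // Round down, so only the peak itself gets the full block.
      return BLOCKS[Math.floor((tokens / peak) * (BLOCKS.length - 1))];
    })
    .join("");
}

console.log(sparkline([0, 36100, 134400])); // ▁▂█
console.log(sparkline([0, 361, 1344])); // ▁▂█
```

The two calls draw the same chart at very different fill levels, which is why the percentage is the figure to read for absolute use.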

## Dependencies

| Name | Version | License (SPDX) | Source |
| --- | --- | --- | --- |
| None | | | |

## Third-party notices

None.

---

Shared as-is as part of claude-code-playground. Not an official Anthropic product; no support or maintenance is implied. See the root README and LICENSE.
